# Resume Generator

Generate professional resumes using the Claude Agent SDK and its web search capability.

## Features

- Researches a person using web search (LinkedIn, company pages, news, GitHub)
- Generates a professional one-page resume as a `.docx` file
- Uses the `docx` library for Word document generation

## Usage

```bash
npm install
npm start "Person Name"
```
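
A minimal sketch of how an entry point could pass that name to the agent. It assumes the `@anthropic-ai/claude-agent-sdk` package and its `query` function. The `buildPrompt` and `main` helpers, the prompt wording, and the `Write` and `Bash` entries in the tool list are hypothetical and may differ from this project's source.

```javascript
// Hypothetical helper: turns the CLI argument into instructions for the agent.
function buildPrompt(name) {
  return [
    `Research the professional background of ${name} using WebSearch.`,
    "Collect their current role, past experience, education, and skills.",
    "Write a JavaScript file that builds a one-page resume with the docx library,",
    "then run it so the result is saved to agent/custom_scripts/resume.docx.",
  ].join("\n");
}

// Hypothetical entry point: runs the agent and prints its final message.
async function main(name) {
  // Assumption: the SDK is installed under this package name.
  const { query } = await import("@anthropic-ai/claude-agent-sdk");
  const run = query({
    prompt: buildPrompt(name),
    // Assumption: Write and Bash let the agent save and execute its script.
    options: { allowedTools: ["WebSearch", "Write", "Bash"], cwd: process.cwd() },
  });
  for await (const message of run) {
    if (message.type === "result") {
      console.log(message.subtype === "success" ? message.result : message.subtype);
    }
  }
}

// A quoted name arrives as a single argument; do nothing if none was given.
const personName = process.argv[2];
if (personName) {
  main(personName).catch((error) => {
    console.error(error);
    process.exitCode = 1;
  });
}
```

The quotes around the name matter: without them, the shell splits a full name into separate arguments and this sketch would see only the first word.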

## How it works

1. Uses the `WebSearch` tool to research the person's professional background
2. Gathers information about their current role, past experience, education, and skills
3. Generates a JavaScript script that builds the resume with the `docx` library
4. Executes the script to produce a `.docx` file
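
Steps 3 and 4 can be sketched as below. For illustration, a fixed template stands in for whatever script the project actually generates. The `profile` fields, the section layout, and the `buildResumeScript` and `runResumeScript` helpers are hypothetical, and running the generated script assumes `docx` is installed and loadable with `require`.

```javascript
const { execFileSync } = require("node:child_process");
const fs = require("node:fs");
const path = require("node:path");

// Step 3 (hypothetical helper): return the source of a standalone docx script.
// Assumed profile shape: { name, currentRole, experience[], education[], skills[] }.
function buildResumeScript(profile, outputPath) {
  // JSON.stringify escapes quotes and newlines, so the embedded values stay valid JS.
  return `
const fs = require("node:fs");
const { Document, HeadingLevel, Packer, Paragraph } = require("docx");

const profile = ${JSON.stringify(profile, null, 2)};

// One heading followed by one bullet per item.
const section = (title, items) => [
  new Paragraph({ text: title, heading: HeadingLevel.HEADING_2 }),
  ...items.map((text) => new Paragraph({ text, bullet: { level: 0 } })),
];

const doc = new Document({
  sections: [
    {
      children: [
        new Paragraph({ text: profile.name, heading: HeadingLevel.TITLE }),
        new Paragraph({ text: profile.currentRole }),
        ...section("Experience", profile.experience),
        ...section("Education", profile.education),
        ...section("Skills", profile.skills),
      ],
    },
  ],
});

Packer.toBuffer(doc).then((buffer) => {
  fs.writeFileSync(${JSON.stringify(outputPath)}, buffer);
});
`;
}

// Step 4 (hypothetical helper): save the script, run it with Node, return its stdout.
function runResumeScript(source, scriptPath) {
  fs.mkdirSync(path.dirname(scriptPath), { recursive: true });
  fs.writeFileSync(scriptPath, source);
  return execFileSync(process.execPath, [scriptPath], { encoding: "utf8" });
}

module.exports = { buildResumeScript, runResumeScript };
```

For example, pass the result of `buildResumeScript(profile, "agent/custom_scripts/resume.docx")` to `runResumeScript` along with a script path ending in `.cjs`, so that `require` works even when `package.json` sets `"type": "module"`. The sketch does not enforce the one-page limit; that depends on how much content `profile` holds.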

## Output

The generated resume is saved to `agent/custom_scripts/resume.docx`.
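
A quick way to confirm that a run produced a plausible file, assuming you run it from the project root. A `.docx` file is a ZIP archive whose main content conventionally lives in `word/document.xml`, so this sketch checks for both. The `looksLikeDocx` helper is hypothetical and not part of the project.

```javascript
const fs = require("node:fs");

// First four bytes of a ZIP local file header ("PK\x03\x04").
const ZIP_SIGNATURE = Buffer.from([0x50, 0x4b, 0x03, 0x04]);

// Hypothetical helper: a heuristic check, not a full validation of the document.
function looksLikeDocx(filePath) {
  if (!fs.existsSync(filePath)) return false;
  const data = fs.readFileSync(filePath);
  // ZIP entry names are stored uncompressed, so a byte search can find them.
  return data.subarray(0, 4).equals(ZIP_SIGNATURE) && data.includes("word/document.xml");
}

// Assumption: the working directory is the project root.
console.log(looksLikeDocx("agent/custom_scripts/resume.docx"));
```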
